# Litigation Counsel Plugin

In-house litigation counsel support for managing a portfolio of matters. Cold-start captures your risk calibration, dispute landscape, and house style — the frame every matter is triaged against. Uniform intake turns new matters into structured log entries and per-matter history files. Status rollups and deep-dive briefings read from the log.

Built for counsel who own many matters at once, most of which are run by outside firms. This plugin is a thinking partner, not a matter management system. If you have LawVu / SimpleLegal / Onit, this does not replace them — it sits alongside, as your structured reasoning layer.

**Every output is a draft for attorney review (cited, flagged, and gated), not a legal conclusion.** The plugin does the work: reads the documents, applies your playbook, finds the issues, drafts the memo. A lawyer reviews, verifies, and decides. Citations are tagged by source so you know which ones came from a research tool and which ones need checking. Privilege markers are applied conservatively so nothing is waived by accident. Consequential actions (filing, sending, executing) are gated behind explicit confirmation.

## Prerequisites

Several features reference Gmail and scheduled-tasks integrations. These require MCP servers configured in your environment; they are not bundled. Each has a manual fallback:

- **Gmail MCP**: `/litigation-legal:oc-status` creates Gmail drafts if authenticated; otherwise it falls back to markdown drafts in `oc-status/[YYYY-MM-DD]/[slug].md` for manual sending.
- **Scheduled-tasks MCP**: no automatic scheduling ships with the plugin. Set a recurring calendar reminder to invoke the weekly commands.

The plugin runs end-to-end without either; the integrations are additive.
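
The Gmail step amounts to a single branch after the markdown file is written. A minimal sketch, assuming a hypothetical `deliver_oc_draft` helper and a hypothetical `create_gmail_draft` callback standing in for the Gmail MCP; the `oc-status/[YYYY-MM-DD]/[slug].md` path comes from this README, and the markdown-first order comes from the `oc-status` skill.

```python
from datetime import date
from pathlib import Path
from typing import Callable, Optional


def deliver_oc_draft(  # hypothetical helper, not part of the plugin
    root: Path,
    slug: str,
    body: str,
    on: date,
    create_gmail_draft: Optional[Callable[[str, str], None]] = None,
) -> str:
    """Write one status-request draft to a file, and also to Gmail if available."""
    # Always write oc-status/[YYYY-MM-DD]/[slug].md, the persistent record.
    path = root / "oc-status" / on.isoformat() / f"{slug}.md"
    path.parent.mkdir(parents=True, exist_ok=True)
    path.write_text(body, encoding="utf-8")
    if create_gmail_draft is not None:
        # Pass the callback only when Gmail is authenticated.
        create_gmail_draft(slug, body)
    return str(path)
```

Either way the result is a draft rather than a sent message, so sending stays a human step.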

## Who this is for

| Role | Primary use |
|---|---|
| **In-house litigation counsel** | All of it — intake, triage, status, history, briefings |
| **Associate GC / Deputy GC** | Portfolio oversight, board reporting rollups |
| **GC** | Quick status on the portfolio, deep dive on any one matter |

## First run: cold-start

The cold-start interview writes the *house* practice profile — persistent across every matter. Three pillars:

- **Risk calibration** — appetite, materiality thresholds, reserve/disclosure triggers, settlement authority, insurance profile, severity-likelihood matrix
- **Landscape** — company, geographies, regulated status, dispute patterns, frequent adversaries, outside counsel bench, internal stakeholders
- **House style** — board/audit committee memo format, reserve memo format, outside counsel directive style, privilege conventions, escalation norms

It offers sensible defaults at each step (e.g., a 3×3 severity-likelihood grid) and keeps everything freeform-editable. If you don't have a written framework yet, the interview forces you to articulate one.

```
/litigation-legal:cold-start-interview
```

Your configuration is stored at `~/.claude/plugins/config/claude-for-legal/litigation-legal/CLAUDE.md` and survives plugin updates.
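
To make the 3×3 severity-likelihood grid concrete, here is a minimal sketch of one as a lookup table. The level names and the cell ratings are the defaults in the plugin's `CLAUDE.md` template, which you can overwrite; `risk_rating` is a hypothetical helper for illustration.

```python
# Level names, shared by both axes.
LEVELS = ("low", "medium", "high")

# Default ratings. Rows are severity, columns are likelihood.
GRID = (
    ("Routine", "Routine", "Monitor"),    # low severity
    ("Routine", "Priority", "Priority"),  # medium severity
    ("Monitor", "Priority", "Critical"),  # high severity
)


def risk_rating(severity: str, likelihood: str) -> str:  # hypothetical helper
    """Look up the rating; an unknown level raises ValueError."""
    return GRID[LEVELS.index(severity)][LEVELS.index(likelihood)]


print(risk_rating("high", "medium"))  # Priority
```

A lookup table, unlike a multiplied score, lets you overrule any single cell to match your risk appetite.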

## Commands

| Command | What it does |
|---|---|
| `/litigation-legal:cold-start-interview` | Cold-start → writes house `~/.claude/plugins/config/claude-for-legal/litigation-legal/CLAUDE.md` |
| `/litigation-legal:matter-intake` | Uniform intake → writes `matters/[slug]/` + appends to `_log.yaml` |
| `/litigation-legal:portfolio-status` | Portfolio rollup — risk distribution, upcoming deadlines, stale matters |
| `/litigation-legal:matter-briefing [slug]` | Deep briefing on one matter — read-ready before a GC or outside counsel call |
| `/litigation-legal:matter-update [slug]` | Append a dated event to a matter's history; refresh the log's `last_updated` |
| `/litigation-legal:matter-close [slug]` | Archive a matter out of the active portfolio (retained, not deleted) |
| `/litigation-legal:demand-intake [title]` | Pre-drafting context gathering for a demand letter (payment / breach / C&D / employment separation / preservation) |
| `/litigation-legal:demand-draft [slug]` | Draft the letter from intake — runs FRE 408 / privilege gate, outputs `.docx`, writes post-send checklist |
| `/litigation-legal:demand-received [path]` | Triage an inbound demand letter: options analysis, portfolio cross-check, handoff to `matter-intake` or `demand-intake` |
| `/litigation-legal:subpoena-triage [path]` | Triage a subpoena — classify, scope/burden/privilege, objections framework, compliance plan |
| `/litigation-legal:legal-hold [slug] [--issue/--refresh/--release/--status]` | Issue, refresh, release, or report holds — writes `.docx` + updates log |
| `/litigation-legal:chronology [slug]` | Build or update a chronology from declared doc sources + uploads — tagged by significance per matter theory |
| `/litigation-legal:oc-status` | Draft weekly outside counsel (OC) status-request emails across the portfolio; Gmail drafts if the Gmail MCP is available |
| `/litigation-legal:claim-chart` | Build or review an element chart — patent claim chart (infringement / invalidity / review) or civil element chart (any cause of action or defense) with gap detection |
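
The three views in the portfolio rollup (risk distribution, upcoming deadlines, stale matters) can be sketched over log entries already loaded as dicts. `last_updated` and the exclusion of closed matters come from this README; the `status`, `risk`, and `next_deadline` fields, the 60-day deadline horizon, the 30-day stale window, and the separate overdue flag come from the `portfolio-status` skill. The `slug` key, the sample matters, and `rollup` itself are this sketch's own.

```python
from collections import Counter
from datetime import date, timedelta


def rollup(matters, today, horizon_days=60, stale_days=30):  # hypothetical helper
    """Summarize active matters."""
    active = [m for m in matters if m["status"] != "closed"]
    horizon = today + timedelta(days=horizon_days)
    upcoming = sorted(
        (m["next_deadline"], m["slug"])
        for m in active
        if m.get("next_deadline") and today <= m["next_deadline"] <= horizon
    )
    # Overdue deadlines are flagged separately.
    overdue = [
        m["slug"]
        for m in active
        if m.get("next_deadline") and m["next_deadline"] < today
    ]
    stale = [
        m["slug"] for m in active if (today - m["last_updated"]).days > stale_days
    ]
    return {
        "risk": dict(Counter(m["risk"] for m in active)),
        "upcoming": upcoming,
        "overdue": overdue,
        "stale": stale,
    }


# Made-up sample entries.
log = [
    {"slug": "acme-supply", "status": "active", "risk": "high",
     "last_updated": date(2025, 2, 20), "next_deadline": date(2025, 3, 14)},
    {"slug": "beta-lease", "status": "active", "risk": "medium",
     "last_updated": date(2024, 12, 1)},
    {"slug": "gamma-ip", "status": "closed", "risk": "low",
     "last_updated": date(2024, 6, 1)},
]
report = rollup(log, today=date(2025, 3, 1))
print(report["stale"])  # ['beta-lease']
```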

## Skills

| Skill | Purpose |
|---|---|
| **cold-start-interview** | House practice profile — risk calibration, landscape, style |
| **matter-intake** | Uniform intake questions; writes matter file + log row |
| **portfolio-status** | Rollup across the log — risk, deadlines, staleness |
| **matter-briefing** | Deep read of one matter from its file + history |
| **matter-update** | Structured event append; updates `last_updated` in log |
| **matter-close** | Archives a matter out of the active portfolio (retained, not deleted); captures outcome |
| **demand-intake** | Adaptive context gathering for a demand letter — parties, facts, leverage, privilege filters |
| **demand-draft** | FRE 408 / privilege gate, then drafts `.docx` with `[CITE:___]` placeholders; writes post-send checklist; offers matter creation |
| **demand-received** | Triage an inbound demand — merit, options, portfolio cross-check |
| **subpoena-triage** | Classify subpoena, analyze scope/burden/privilege, produce objections framework + compliance plan |
| **legal-hold** | Issue / refresh / release / status-report on holds; writes `.docx` notice; updates log's `legal_hold` fields |
| **chronology** | Extract dated events from declared doc sources + uploads; de-dupe; tag significance per matter theory |
| **oc-status** | Weekly portfolio-wide OC status-request email drafter; markdown + Gmail drafts |
| **claim-chart** | Patent claim chart (infringement / invalidity / review) or civil element chart (any cause of action or defense). Element-by-element mapping, every cell pin-cited, gap detection. Ships with a cause-of-action template library. |
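
Two mechanical checks you can run on an element chart: an element with nothing mapped to it, and a cell with no pin cite. A minimal sketch, assuming a hypothetical `Evidence` record and `find_gaps` helper; the four contract elements and the exhibits are made-up placeholders, not an entry from the template library, and real elements vary by jurisdiction.

```python
from dataclasses import dataclass


@dataclass
class Evidence:  # hypothetical record for one chart cell
    fact: str
    pin_cite: str = ""


def find_gaps(chart: dict[str, list[Evidence]]) -> dict[str, str]:  # hypothetical
    """Return each element that is unsupported or has an uncited cell."""
    gaps = {}
    for element, cells in chart.items():
        if not cells:
            gaps[element] = "no evidence"
        elif any(not cell.pin_cite for cell in cells):
            gaps[element] = "missing pin cite"
    return gaps


# Placeholder elements and exhibits.
chart = {
    "formation": [Evidence("Signed agreement", "Ex. A at 12")],
    "performance": [Evidence("Goods delivered", "Ex. B at 3")],
    "breach": [Evidence("Invoice unpaid")],
    "damages": [],
}
print(find_gaps(chart))  # {'breach': 'missing pin cite', 'damages': 'no evidence'}
```

This finds only mechanical gaps. Whether cited evidence actually satisfies an element is a judgment call for counsel.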

## Interactive commands vs. scheduled agents

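The commands above run when you invoke them, while you're working a matter. The agent below is meant to run on a schedule, covering what moves while you're not looking. No automatic scheduling ships with the plugin (see Prerequisites), so you supply the trigger: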

| Agent | What it watches | Default cadence |
|---|---|---|
| **docket-watcher** | Court dockets for matters in the active portfolio — pulls new filings, computes candidate deadlines, cross-references each matter's history and deliverables | Weekly |
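
As an illustration of what computing a candidate deadline involves, the sketch below counts forward in the style of FRCP 6(a)(1): exclude the trigger day, count every calendar day, and roll past a last day that is a Saturday, Sunday, or legal holiday. The choice of that rule, the `candidate_deadline` name, and the caller-supplied holiday set are assumptions; this README does not say which rules the agent applies.

```python
from datetime import date, timedelta


def candidate_deadline(trigger: date, days: int, holidays=frozenset()) -> date:
    """Hypothetical forward count; holidays is an assumed set of dates."""
    # Adding N days excludes the trigger day and counts weekends in between.
    due = trigger + timedelta(days=days)
    # weekday() returns 5 for Saturday and 6 for Sunday.
    while due.weekday() >= 5 or due in holidays:
        due += timedelta(days=1)
    return due


# 14 days from Saturday 2025-03-01 lands on a Saturday and rolls to Monday.
print(candidate_deadline(date(2025, 3, 1), 14))  # 2025-03-17
```

The sketch ignores local rules, standing orders, added days for certain methods of service, and backward-counted periods, which is why the result is a candidate and not a calendar entry.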

## How the data is organized

```
litigation-legal/
├── CLAUDE.md                          # HOUSE practice profile — risk, landscape, style
├── matters/
│   ├── _log.yaml                      # the portfolio ledger (one entry per matter)
│   └── [matter-slug]/
│       ├── matter.md                  # matter-specific intake + theory + posture
│       ├── history.md                 # append-only event log
│       ├── chronology.md              # advocacy-facing timeline (on demand)
│       └── legal-hold-v[N].docx       # hold notices (issue, refresh, release)
├── demand-letters/                    # outbound demands
│   └── [slug]/
│       ├── intake.md
│       ├── draft-v1.docx
│       └── checklist.md
├── inbound/                           # incoming demands, subpoenas, regulator letters
│   └── [slug]/
│       ├── incoming.[ext]
│       ├── triage.md
│       └── response-v1.docx           # if we respond
└── oc-status/                         # weekly OC status-request drafts
    └── [YYYY-MM-DD]/
        ├── _summary.md
        └── [slug].md                  # one email per matter
```

The folders are separate because each has a distinct workflow. Matters get tracked in the portfolio; demand letters and inbound items may or may not rise to a matter; OC status drafts are periodic artifacts. When items relate, the `related_matters` field and cross-links in `matter.md` tie them together.

The log is YAML so the rollup skills can parse it. Per-matter working files are markdown because that's where you read and edit. Both are stored in the folder as plain text, with nothing proprietary. Drafted letters, responses, and hold notices are `.docx`.

## Connectors and citation verification

**Connect a research tool first — the citation guardrails depend on it.** Without one, every cite is tagged `[verify]` and the reviewer note above each deliverable records that sources weren't verified. The plugin works either way; it just does more of the verification for you when a research tool is connected.

The legal research connectors in this plugin aren't just data sources; they're the difference between a verified citation and a citation you have to check. A citation retrieved through one of these is tagged with its source and can be traced back:

- **CourtListener**: U.S. court opinions, PACER dockets, citation verification
- **Trellis**: state trial court dataset (dockets, rulings, verdicts, judge and opposing counsel analytics)
- **Everlaw**: your eDiscovery projects
- **Aurora**: read-only Consilio eDiscovery, every record cited to source

A citation from the model's knowledge or from web search is tagged `[verify]` or `[verify-pinpoint]` and should be checked against a primary source before anyone relies on it. The plugin tiers its citations so your verification time goes where it matters.
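
The tiering rule can be sketched as a small function. The four connector names and the `[verify]` tag come from this README; `tag_citation` is a hypothetical helper, and the case name is fictional.

```python
# Sources whose citations can be traced back.
RESEARCH_TOOLS = {"CourtListener", "Trellis", "Everlaw", "Aurora"}


def tag_citation(cite: str, source: str) -> tuple[str, str]:
    """Hypothetical tagger: trust is an allowlist, everything else is flagged."""
    if source in RESEARCH_TOOLS:
        return cite, source
    return cite, "[verify]"


print(tag_citation("Doe v. Roe", "CourtListener"))  # ('Doe v. Roe', 'CourtListener')
print(tag_citation("Doe v. Roe", "web search"))     # ('Doe v. Roe', '[verify]')
```

With an allowlist, an unrecognized source fails toward more checking rather than less.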

## Integrations

Ships with these general-purpose connectors in `.mcp.json`:

- **Slack** — search messages, read channels, find discussions
- **Google Drive** — search, read, and fetch documents

The plugin is designed to be useful with nothing connected. If you later want to pull from Relativity, DISCO, contract lifecycle management (CLM) systems, or email, integration skills can be added without changing the core architecture.

## How it learns

Your practice profile at `~/.claude/plugins/config/claude-for-legal/litigation-legal/CLAUDE.md` isn't static — it improves as you use the plugin. Skills tell you when an output used a default you should tune. You can re-run setup, edit the file directly, or tell a skill to record a new position.

## Notes

- Every skill reads from `~/.claude/plugins/config/claude-for-legal/litigation-legal/CLAUDE.md` first. If your risk appetite changes or you bring on new outside counsel, update it — don't paper over it in individual matters.
- `## Company profile` is the first section of `~/.claude/plugins/config/claude-for-legal/litigation-legal/CLAUDE.md` by convention. If you run other `-legal` plugins, you can copy it across rather than re-entering the same context.
- `_log.yaml` is the source of truth for portfolio state. Keep it clean.
- Matter history is append-only. If something was wrong, note the correction as a new entry — don't edit the past.
- Closed matters stay in `_log.yaml` (searchable history). `/litigation-legal:portfolio-status` filters them out of active rollups by default.
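
The append-only rule, including corrections, can be sketched as a writer that adds a new entry to `history.md` and never changes a past one. The entry heading and the most-recent-at-top order follow the history file that `matter-intake` seeds; `append_history` and the correction wording are the example's own.

```python
from datetime import date
from pathlib import Path
from typing import Optional


def append_history(  # hypothetical helper
    matter_dir: Path, on: date, title: str, text: str, corrects: Optional[date] = None
) -> None:
    """Add a dated entry; a correction names the entry it supersedes."""
    prefix = f"Correction to {corrects.isoformat()} entry: " if corrects else ""
    path = matter_dir / "history.md"
    # Most recent at top: the new entry goes under the header's "---" line,
    # and earlier entries are left untouched.
    header, rule, entries = path.read_text(encoding="utf-8").partition("\n---\n")
    entry = f"\n## {on.isoformat()} — {title}\n\n{prefix}{text}\n"
    path.write_text(header + rule + entry + entries, encoding="utf-8")
```

The wrong entry and its correction both stay on the record, so a later briefing can see what was believed and when.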

## Inline marker conventions

Three markers appear in skill outputs and drafts, separate from the lowercase `[verify]` and `[verify-pinpoint]` citation tags. They are action items, not disclaimers:

- `[CITE: specific cite needed]` — a legal authority placeholder. Counsel fills or confirms before sending.
- `[VERIFY: specific fact]` — a factual assertion not yet confirmed to source. Counsel verifies before relying.
- `[SME VERIFY: specific judgment call]` — a judgment (merit read, significance tag, objection strength, privilege status) that requires subject-matter expert review. SME = licensed attorney qualified in the relevant jurisdiction / area. Used liberally — anything judgment-heavy should carry this.

A draft or triage with unresolved markers is not final, regardless of how polished it reads.
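
Because the markers share one shape, a draft can be scanned for leftovers before it goes out. A minimal sketch, assuming the draft is available as plain text and that marker notes contain no `]`; `unresolved_markers` and the sample draft are hypothetical, not part of the plugin.

```python
import re

# Matches [CITE: ...], [VERIFY: ...], and [SME VERIFY: ...], plus [CITE:___].
# Case-sensitive, so lowercase [verify] tags are not matched.
MARKER = re.compile(r"\[(SME VERIFY|VERIFY|CITE):\s*([^\]]*)\]")


def unresolved_markers(text: str) -> list[tuple[int, str, str]]:  # hypothetical
    """Return (line number, marker kind, note) for every open marker."""
    return [
        (text.count("\n", 0, m.start()) + 1, m.group(1), m.group(2).strip())
        for m in MARKER.finditer(text)
    ]


# Made-up draft text.
draft = (
    "Payment was due on March 1 [VERIFY: due date].\n"
    "The claim is timely [CITE:___] [SME VERIFY: accrual date].\n"
)
for line, kind, note in unresolved_markers(draft):
    print(f"line {line}: {kind}: {note}")
```

An empty result means only that no markers remain, not that the draft has been reviewed.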

## Testing & QA

